# Playground Plugin

Creates interactive HTML playgrounds: self-contained, single-file explorers that let users configure something through visual controls, see a live preview, and copy the resulting prompt.

## What is a Playground?

A playground is a self-contained HTML file with:
- Interactive controls on one side
- A live preview on the other
- A prompt output at the bottom with a copy button
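
A minimal sketch of that three-part layout, written as a Node.js script that prints the page. The function name, element ids, styling, and the single corner-radius control are illustrative assumptions, not the plugin's actual output.

```javascript
// Hypothetical generator: the function name, element ids, and the radius
// control are assumptions for illustration, not part of the plugin.
function buildPlaygroundHtml() {
  return `<!DOCTYPE html>
<html lang="en">
<head>
<meta charset="utf-8">
<title>Card playground</title>
<style>
  /* Controls and preview side by side; prompt output spans the bottom row. */
  body { display: grid; grid-template-columns: 1fr 2fr; gap: 16px; }
  #output { grid-column: 1 / -1; }
  #card { width: 160px; height: 100px; background: #4a6cf7; }
</style>
</head>
<body>
<section id="controls">
  <label>Corner radius
    <input id="radius" type="range" min="0" max="32" value="8">
  </label>
</section>
<section id="preview"><div id="card"></div></section>
<section id="output">
  <pre id="prompt-text"></pre>
  <button id="copy">Copy</button>
</section>
<script>
  const radiusInput = document.getElementById("radius");
  const card = document.getElementById("card");
  const promptText = document.getElementById("prompt-text");

  // Redraw the preview and the prompt from the current control value.
  function render() {
    card.style.borderRadius = radiusInput.value + "px";
    promptText.textContent =
      "Give the card a " + radiusInput.value + "px corner radius.";
  }

  radiusInput.addEventListener("input", render);
  document.getElementById("copy").addEventListener("click", () =>
    navigator.clipboard.writeText(promptText.textContent));
  render();
</script>
</body>
</html>`;
}

console.log(buildPlaygroundHtml());
```

Saved under a hypothetical name such as `build.js`, running `node build.js > playground.html` produces one file with its styles and script inline. `navigator.clipboard` is only available in secure contexts, so a real page may also want a fallback for copying.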

The user adjusts the controls, watches the preview update, then copies the generated prompt back into Claude.
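
One way to model that loop is a single state object that every control updates and from which the preview and prompt are redrawn. This sketch assumes three hypothetical settings for a card and mentions only the values that differ from their defaults; all names and the prompt wording are illustrative.

```javascript
// Hypothetical settings and wording, assumed for illustration only.
const DEFAULTS = { radius: 8, padding: 16, theme: "light" };
const DESCRIBE = {
  radius: (value) => `a ${value}px corner radius`,
  padding: (value) => `${value}px of padding`,
  theme: (value) => `a ${value} theme`,
};

// Describe only the settings the user changed from their defaults.
function buildPrompt(state) {
  const changes = Object.keys(DEFAULTS)
    .filter((key) => state[key] !== DEFAULTS[key])
    .map((key) => DESCRIBE[key](state[key]));
  if (changes.length === 0) return "Keep the card as it is.";
  return `Update the card to use ${changes.join(", ")}.`;
}

// Call render once at startup and again after every control change.
function createPlayground(render) {
  let state = { ...DEFAULTS };
  render(state, buildPrompt(state));
  return {
    set(key, value) {
      state = { ...state, [key]: value };
      render(state, buildPrompt(state));
    },
  };
}

// Stand-in renderer that records each prompt instead of touching the DOM.
const prompts = [];
const playground = createPlayground((state, prompt) => prompts.push(prompt));
playground.set("radius", 12);
playground.set("theme", "dark");
console.log(prompts[prompts.length - 1]);
// Update the card to use a 12px corner radius, a dark theme.
```

Deriving both views from the same state keeps the copied prompt in step with what the user sees. In a browser, an input's `value` is a string, so numeric controls should be converted with `Number(...)` before calling `set`.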

## When to Use

Use this plugin when the user asks for an interactive playground, explorer, or visual tool for a topic, especially when the input space is large, visual, or structural, and therefore hard to express in plain text.

## Templates

The plugin's playground skill includes templates for common playground types:
- **design-playground**: Visual design decisions (components, layouts, spacing, color, typography)
- **data-explorer**: Data and query building (SQL, APIs, pipelines, regex)
- **concept-map**: Learning and exploration (concept maps, knowledge gaps, scope mapping)
- **document-critique**: Document review (suggestions with an approve/reject/comment workflow)
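
As an illustration of the approve/reject/comment workflow in **document-critique**, here is a sketch of how review decisions might be turned into a prompt.

```javascript
// Sample suggestions using the template's field names and statuses.
const suggestions = [
  { lineRef: "Line 3", suggestion: "Shorten the opening sentence", status: "approved", userComment: "" },
  { lineRef: "Line 12", suggestion: "Add an example", status: "approved", userComment: "keep it short" },
  { lineRef: "Line 20", suggestion: "Remove the list", status: "rejected", userComment: "" },
  { lineRef: "Line 25", suggestion: "Rename the heading", status: "pending", userComment: "" },
];

// Format one suggestion, appending the reviewer's comment when present.
function formatSuggestion({ lineRef, suggestion, userComment }) {
  return `**${lineRef}:** ${suggestion}` + (userComment ? `\n  → User note: ${userComment}` : "");
}

// Group decided suggestions by status; pending ones are left out.
function buildReviewPrompt(items) {
  const sections = [
    ["approved", "Approved Improvements"],
    ["rejected", "Rejected (for context)"],
  ];
  const lines = [];
  for (const [status, heading] of sections) {
    const matching = items.filter((item) => item.status === status);
    if (matching.length > 0) {
      lines.push(heading, ...matching.map(formatSuggestion));
    }
  }
  return lines.join("\n");
}

console.log(buildReviewPrompt(suggestions));
// Approved Improvements
// **Line 3:** Shorten the opening sentence
// **Line 12:** Add an example
//   → User note: keep it short
// Rejected (for context)
// **Line 20:** Remove the list
```

Listing rejected suggestions explicitly tells Claude which changes the user has already considered and declined.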

## Installation

Add this plugin to your Claude Code configuration to enable the playground skill.
