---
name: playground
description: Creates interactive HTML playgrounds — self-contained single-file explorers that let users configure something visually through controls, see a live preview, and copy out a prompt. Use when the user asks to make a playground, explorer, or interactive tool for a topic.
---

# Playground Builder

A playground is a self-contained HTML file with interactive controls on one side, a live preview on the other, and a prompt output at the bottom with a copy button. The user adjusts controls, explores visually, then copies the generated prompt back into Claude.

## When to use this skill

Use this skill when the user asks for an interactive playground, explorer, or visual tool for a topic, especially when the input space is large, visual, or structural and hard to express as plain text.

## How to use this skill

1. **Identify the playground type** from the user's request.
2. **Load the matching template** from `templates/`:
   - `templates/design-playground.md` — Visual design decisions (components, layouts, spacing, color, typography)
   - `templates/data-explorer.md` — Data and query building (SQL, APIs, pipelines, regex)
   - `templates/concept-map.md` — Learning and exploration (concept maps, knowledge gaps, scope mapping)
   - `templates/document-critique.md` — Document review (suggestions with approve/reject/comment workflow)
   - `templates/diff-review.md` — Code review (git diffs, commits, PRs with line-by-line commenting)
   - `templates/code-map.md` — Codebase architecture (component relationships, data flow, layer diagrams)
3. **Follow the template** to build the playground. If the topic doesn't fit any template cleanly, use the closest one and adapt it.
4. **Open in browser.** After writing the HTML file, launch it in the user's default browser: run `open <filename>.html` on macOS, `xdg-open <filename>.html` on Linux, or `start <filename>.html` on Windows.
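
Between writing the file and opening it, a quick scan can catch references that would stop the playground from being self-contained. This is a minimal sketch: `findExternalRefs` is a hypothetical helper, and it assumes a regex heuristic is good enough (it does not parse HTML and misses URLs built at runtime).

```javascript
// Hypothetical helper: list files or URLs the page would need besides itself.
// Assumption: attribute values are quoted; this is a heuristic, not a parser.
function findExternalRefs(html) {
  const patterns = [
    /<(?:script|img|iframe)\b[^>]*\ssrc=["']([^"']+)["']/gi, // src attributes
    /<link\b[^>]*\shref=["']([^"']+)["']/gi,                 // stylesheets, icons
    /\burl\(\s*["']?([^"')\s]+)/g,                           // CSS url(...)
    /@import\s+["']([^"']+)["']/gi,                          // CSS @import "..."
  ];

  const found = new Set();
  for (const pattern of patterns) {
    for (const match of html.matchAll(pattern)) {
      const ref = match[1];
      // Inline data URIs and in-page fragments keep the file self-contained
      if (!ref.startsWith('data:') && !ref.startsWith('#')) found.add(ref);
    }
  }
  return [...found];
}
```

An empty result suggests the file is ready to open; anything listed should be inlined or removed.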

## Core requirements (every playground)

- **Single HTML file.** Inline all CSS and JS. No external dependencies.
- **Live preview.** Updates instantly on every control change. No "Apply" button.
- **Prompt output.** Natural language, not a value dump. Only mentions non-default choices. Includes enough context to act on without seeing the playground. Updates live.
- **Copy button.** Clipboard copy with brief "Copied!" feedback.
- **Sensible defaults + presets.** Looks good on first load. Include 3-5 named presets that snap all controls to a cohesive combination.
- **Dark theme.** System font for UI, monospace for code/values. Minimal chrome.
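
One way to meet the copy-button requirement is sketched here. The function name `wireCopyButton`, the 1500 ms delay, and the "Copy failed" label are assumptions for illustration; the clipboard object is expected to be the browser's `navigator.clipboard`.

```javascript
// Hypothetical helper: copy the prompt text and show brief feedback.
// Assumption: 1500 ms is long enough to notice the feedback.
function wireCopyButton(button, promptEl, clipboard, delayMs = 1500) {
  const label = button.textContent; // original label, restored after feedback
  let timer;

  button.addEventListener('click', async () => {
    try {
      await clipboard.writeText(promptEl.textContent);
      button.textContent = 'Copied!';
    } catch {
      // Reached if the clipboard API is missing or the write is rejected
      button.textContent = 'Copy failed';
    }
    clearTimeout(timer); // restart the countdown on repeated clicks
    timer = setTimeout(() => { button.textContent = label; }, delayMs);
  });
}
```

In the page, call it as `wireCopyButton(copyButton, promptEl, navigator.clipboard)`, where both element variables are hypothetical names. Reading `textContent` at click time means the latest prompt is always the one copied.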

## State management pattern

Keep a single state object. Every control writes to it, and every render reads from it.

```javascript
const state = { /* all configurable values */ };

function updateAll() {
  renderPreview(); // update the visual
  updatePrompt();  // rebuild the prompt text
}
// Every control calls updateAll() on change
```
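
A minimal sketch of wiring controls and presets to that single state object follows. It assumes numeric inputs whose `name` attribute matches a state key; `createPlayground`, the default values, and the preset names are hypothetical.

```javascript
// Hypothetical defaults and presets, for illustration only
const DEFAULTS = Object.freeze({ borderRadius: 8, shadowBlur: 8 });
const PRESETS = {
  Flat: { borderRadius: 0, shadowBlur: 0 },
  Soft: { borderRadius: 16, shadowBlur: 12 },
  Floating: { shadowBlur: 24 }, // omitted keys fall back to DEFAULTS
};

// Assumption: each input is numeric and its name matches a state key
function createPlayground(inputs, updateAll) {
  const state = { ...DEFAULTS };

  // Push state back into the controls, then re-render
  function sync() {
    for (const input of inputs) input.value = String(state[input.name]);
    updateAll(state);
  }

  for (const input of inputs) {
    // 'input' fires while a slider is dragged, which keeps the preview live
    input.addEventListener('input', () => {
      state[input.name] = Number(input.value); // DOM values are strings
      updateAll(state);
    });
  }

  function applyPreset(name) {
    Object.assign(state, DEFAULTS, PRESETS[name]); // reset, then overlay
    sync();
  }

  sync(); // first render uses the defaults
  return { state, applyPreset };
}
```

The `Number()` conversion matters: comparing the string `"8"` to the number `8` with `!==` would mark an unchanged value as non-default. Resetting to `DEFAULTS` before overlaying a preset makes each preset produce the same result regardless of earlier tweaks.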

## Prompt output pattern

```javascript
function updatePrompt() {
  const parts = [];

  // Only mention non-default values
  if (state.borderRadius !== DEFAULTS.borderRadius) {
    parts.push(`border-radius of ${state.borderRadius}px`);
  }

  // Use qualitative language alongside numbers
  if (state.shadowBlur > 16) parts.push('a pronounced shadow');
  else if (state.shadowBlur > 0) parts.push('a subtle shadow');

  prompt.textContent = `Update the card to use ${parts.join(', ')}.`;
}
```
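
As the number of controls grows, one `if` per option gets repetitive. A possible table-driven variant is sketched here: each option maps to a phrase, and the standard `Intl.ListFormat` API joins the phrases into a natural sentence. `DESCRIBE`, `buildPrompt`, the `subject` parameter, and the default values are hypothetical.

```javascript
// Hypothetical defaults, for illustration only
const DEFAULTS = { borderRadius: 8, shadowBlur: 8 };

// One phrase builder per option
const DESCRIBE = {
  borderRadius: (v) => `a border-radius of ${v}px`,
  shadowBlur: (v) =>
    v === 0 ? 'no shadow' : `a ${v > 16 ? 'pronounced' : 'subtle'} shadow (${v}px blur)`,
};

// Joins items with commas and "and"
const listFormat = new Intl.ListFormat('en', { style: 'long', type: 'conjunction' });

// subject names what is being styled, so the prompt makes sense on its own
function buildPrompt(state, subject) {
  const parts = Object.keys(DESCRIBE)
    .filter((key) => state[key] !== DEFAULTS[key]) // skip default values
    .map((key) => DESCRIBE[key](state[key]));

  if (parts.length === 0) return `Keep ${subject} at its default styling.`;
  return `Update ${subject} to use ${listFormat.format(parts)}.`;
}

console.log(buildPrompt({ borderRadius: 12, shadowBlur: 24 }, 'the pricing card'));
// Update the pricing card to use a border-radius of 12px and a pronounced shadow (24px blur).
```

Because `buildPrompt` returns a string instead of touching the DOM, adding a control only requires a new entry in `DEFAULTS` and `DESCRIBE`.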

## Common mistakes to avoid

- Prompt output is just a value dump → write it as a natural instruction
- Too many controls at once → group them by concern and hide advanced options in a collapsible section
- Preview doesn't update instantly → every control change must trigger immediate re-render
- No defaults or presets → the page starts empty or broken, so ship sensible defaults and named presets
- External dependencies → a CDN outage breaks the playground, so inline all CSS and JS
- Prompt lacks context → include enough that it's actionable without the playground
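
To illustrate grouping controls by concern, this sketch puts each group in a `<fieldset>` and collapses the advanced group in a native `<details>` element, which needs no extra script. The control list, the `Advanced` group name, and `renderControls` are hypothetical, and labels are assumed to be trusted strings that need no HTML escaping.

```javascript
// Hypothetical control definitions, for illustration only
const CONTROLS = [
  { group: 'Shape', name: 'borderRadius', label: 'Border radius', min: 0, max: 32, value: 8 },
  { group: 'Shadow', name: 'shadowBlur', label: 'Blur', min: 0, max: 48, value: 8 },
  { group: 'Advanced', name: 'shadowSpread', label: 'Spread', min: -8, max: 8, value: 0 },
];

// Assumption: names and labels are trusted, so no escaping is applied
function renderSlider({ name, label, min, max, value }) {
  return `<label>${label} <input type="range" name="${name}" min="${min}" max="${max}" value="${value}"></label>`;
}

function renderControls(controls) {
  // Map preserves insertion order, so groups appear as first listed
  const groups = new Map();
  for (const control of controls) {
    if (!groups.has(control.group)) groups.set(control.group, []);
    groups.get(control.group).push(control);
  }

  return [...groups]
    .map(([title, items]) => {
      const body = items.map(renderSlider).join('');
      // <details> without the open attribute starts collapsed
      return title === 'Advanced'
        ? `<details><summary>${title}</summary>${body}</details>`
        : `<fieldset><legend>${title}</legend>${body}</fieldset>`;
    })
    .join('');
}
```

Assign the result to the controls panel's `innerHTML` before attaching event listeners.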
