# Code Map Template

Use this template when the playground visualizes codebase architecture (component relationships, data flow, layer diagrams, or overall system structure) and collects feedback through interactive comments.

## Layout

```
+-------------------+----------------------------------+
|                   |                                  |
|  Controls:        |  SVG Canvas                      |
|  • View presets   |  (nodes + connections)           |
|  • Layer toggles  |  with zoom controls              |
|  • Connection     |                                  |
|    type filters   |  Legend (bottom-left)            |
|                   |                                  |
|  Comments (n):    +----------------------------------+
|  • List of user   |  Prompt output                   |
|    comments with  |  [ Copy Prompt ]                 |
|    delete buttons |                                  |
+-------------------+----------------------------------+
```

Code map playgrounds use an SVG canvas for the architecture diagram. Users click components to add comments, which become part of the generated prompt. Layer and connection filters let users focus on specific parts of the system.

## Control types for code maps

| Decision | Control | Example |
|---|---|---|
| System view | Preset buttons | Full System, Chat Flow, Data Flow, Agent System |
| Visible layers | Checkboxes | Client, Server, SDK, Data, External |
| Connection types | Checkboxes with color indicators | Data Flow (blue), Tool Calls (green), Events (red) |
| Component feedback | Click-to-comment modal | Opens modal with textarea for feedback |
| Zoom level | +/−/reset buttons | Scale SVG for detail |
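
One way to back these controls is a single state object that every button and checkbox updates. This is a minimal sketch: the key names, the contents of each preset, the zoom factors and limits, and the helper names (`applyPreset`, `toggleLayer`, `zoom`) are all assumptions.

```javascript
// Assumed keys, mirroring the example layers and connection types in the table
const LAYERS = ['client', 'server', 'sdk', 'data', 'external'];
const TYPES = ['data-flow', 'tool-call', 'event'];

// Hypothetical preset contents: choose these per codebase
const PRESETS = {
  'Full System': { layers: LAYERS, types: TYPES },
  'Data Flow': { layers: ['client', 'server', 'data'], types: ['data-flow'] },
};

// Map every key in `all` to true when it is listed in `enabled`, else false
const toFlags = (all, enabled) =>
  Object.fromEntries(all.map(key => [key, enabled.includes(key)]));

// Preset button: overwrite both sets of checkboxes at once
function applyPreset(view, name) {
  const preset = PRESETS[name];
  return {
    ...view,
    layers: toFlags(LAYERS, preset.layers),
    connectionTypes: toFlags(TYPES, preset.types),
  };
}

// Layer checkbox: flip a single flag
function toggleLayer(view, layer) {
  return { ...view, layers: { ...view.layers, [layer]: !view.layers[layer] } };
}

// Zoom buttons: action is 'in', 'out', or 'reset' (factors and limits are assumed)
function zoom(view, action) {
  const next = action === 'reset' ? 1 : view.zoom * (action === 'in' ? 1.25 : 0.8);
  return { ...view, zoom: Math.min(3, Math.max(0.5, next)) };
}

let view = applyPreset({ zoom: 1 }, 'Data Flow');
view = zoom(view, 'in');
console.log(view.layers.sdk, view.zoom); // false 1.25
```

Because presets write to the same flags as the checkboxes, a user can pick a preset and then fine-tune it without the two controls disagreeing.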

## Canvas rendering

Use an `<svg>` element with dynamically generated nodes and paths. Key patterns:

- **Nodes:** Rounded rectangles with title and subtitle (file path)
- **Connections:** Bézier curves with arrow markers, styled by type
- **Layer organization:** Group nodes by Y-position bands (e.g., y: 30-80 = Client, y: 130-180 = Server)
- **Click-to-comment:** Click node → open modal → save comment → node gets visual indicator
- **Filtering:** Toggle visibility of nodes by layer, connections by type

```javascript
const nodes = [
  { id: 'api-client', label: 'API Client', subtitle: 'src/api/client.ts',
    x: 100, y: 50, w: 140, h: 45, layer: 'client', color: '#dbeafe' },
  // ...
];

const connections = [
  { from: 'api-client', to: 'server', type: 'data-flow', label: 'HTTP' },
  { from: 'server', to: 'db', type: 'data-flow' },
  // ...
];

function renderDiagram() {
  const visibleNodes = nodes.filter(n => state.layers[n.layer]);
  // Draw connections first (under nodes), then nodes
  connections.forEach(c => drawConnection(c));
  visibleNodes.forEach(n => drawNode(n));
}
```
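
The geometry behind `drawNode` and `drawConnection` can be sketched as two functions that return SVG strings. The helper names (`escapeXml`, `nodeMarkup`, `curvePath`), the corner radius, text offsets, font sizes, and the `server` node's coordinates are assumptions. The curve is a cubic Bézier meant for nodes in different bands.

```javascript
// Escape text so labels and paths cannot break the markup
const escapeXml = text =>
  String(text).replace(/[&<>"']/g, ch => `&#${ch.charCodeAt(0)};`);

// Rounded rectangle with a centered title and subtitle (radius and offsets assumed)
function nodeMarkup(n) {
  const cx = n.x + n.w / 2;
  return [
    `<g data-id="${escapeXml(n.id)}">`,
    `<rect x="${n.x}" y="${n.y}" width="${n.w}" height="${n.h}" rx="8" fill="${n.color}"/>`,
    `<text x="${cx}" y="${n.y + 18}" text-anchor="middle" font-size="12">${escapeXml(n.label)}</text>`,
    `<text x="${cx}" y="${n.y + 34}" text-anchor="middle" font-size="10">${escapeXml(n.subtitle)}</text>`,
    '</g>',
  ].join('');
}

// Cubic Bézier between facing edges; both control points sit at the vertical midpoint
function curvePath(from, to) {
  const goingDown = to.y >= from.y;
  const x1 = from.x + from.w / 2;
  const x2 = to.x + to.w / 2;
  const y1 = goingDown ? from.y + from.h : from.y; // bottom edge going down, top going up
  const y2 = goingDown ? to.y : to.y + to.h;       // top edge going down, bottom going up
  const midY = (y1 + y2) / 2;
  return `M ${x1} ${y1} C ${x1} ${midY}, ${x2} ${midY}, ${x2} ${y2}`;
}

const client = { id: 'api-client', label: 'API Client', subtitle: 'src/api/client.ts',
  x: 100, y: 50, w: 140, h: 45, color: '#dbeafe' };
const server = { x: 300, y: 150, w: 140, h: 45 }; // hypothetical position

console.log(curvePath(client, server)); // M 170 95 C 170 122.5, 370 122.5, 370 150
```

The `data-id` attribute lets one click listener on the `<svg>` find the clicked node with `event.target.closest('[data-id]')`. Connections within a single band usually look better drawn side to side, which this sketch does not handle.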

## Connection types and styling

Define 3-5 connection types with distinct visual styles:

| Type | Color | Style (`stroke-dasharray`) | Use for |
|---|---|---|---|
| `data-flow` | Blue (#3b82f6) | Solid line | Request/response, data passing |
| `tool-call` | Green (#10b981) | Dashed (6,3) | Function calls, API invocations |
| `event` | Red (#ef4444) | Short dash (4,4) | Async events, pub/sub |
| `skill-invoke` | Orange (#f97316) | Long dash (8,4) | Plugin/skill activation |
| `dependency` | Gray (#6b7280) | Dotted | Import/require relationships |
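
The table maps directly onto a lookup that yields SVG stroke attributes. In this sketch the colors and dash patterns come from the table; the `2,3` pattern for the dotted style, the stroke width, and the names `CONNECTION_STYLES` and `strokeAttrs` are assumptions.

```javascript
const CONNECTION_STYLES = {
  'data-flow':    { color: '#3b82f6', dash: null },  // solid line
  'tool-call':    { color: '#10b981', dash: '6,3' },
  'event':        { color: '#ef4444', dash: '4,4' },
  'skill-invoke': { color: '#f97316', dash: '8,4' },
  'dependency':   { color: '#6b7280', dash: '2,3' }, // assumed dotted pattern
};

// Attributes to set on a connection's path element
function strokeAttrs(type) {
  const style = CONNECTION_STYLES[type];
  if (!style) throw new Error(`Unknown connection type: ${type}`);
  // fill must be 'none', otherwise the area under a curve is filled black
  const attrs = { fill: 'none', stroke: style.color, 'stroke-width': 1.5 }; // width assumed
  if (style.dash) attrs['stroke-dasharray'] = style.dash;
  return attrs;
}

console.log(strokeAttrs('tool-call')['stroke-dasharray']); // 6,3
```

Driving the legend and the checkbox color indicators from the same lookup keeps them in sync with the canvas.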

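Use SVG markers for arrowheads. Define one marker per color (typically inside `<defs>`) and reference it from each path's `marker-end` attribute: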

```html
<marker id="arrowhead-blue" markerWidth="8" markerHeight="6" refX="7" refY="3" orient="auto">
  <polygon points="0 0, 8 3, 0 6" fill="#3b82f6"/>
</marker>
```
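
Since this marker hard-codes its fill, each connection color needs its own copy. A small generator avoids writing them by hand. This sketch reuses the marker geometry above and the colors from the table; extending the `arrowhead-blue` naming to the other colors and the helper names are assumptions.

```javascript
// Names other than 'blue' are assumed extensions of the arrowhead-blue id pattern
const ARROW_COLORS = {
  blue: '#3b82f6', green: '#10b981', red: '#ef4444', orange: '#f97316', gray: '#6b7280',
};

// One marker element with the same geometry as the example, in the given fill
const markerMarkup = (name, fill) =>
  `<marker id="arrowhead-${name}" markerWidth="8" markerHeight="6" ` +
  `refX="7" refY="3" orient="auto">` +
  `<polygon points="0 0, 8 3, 0 6" fill="${fill}"/></marker>`;

// All markers wrapped in a single defs element, inserted once at startup
const defsMarkup = '<defs>' +
  Object.entries(ARROW_COLORS).map(([name, fill]) => markerMarkup(name, fill)).join('') +
  '</defs>';

// Value for a path's marker-end attribute
const markerEnd = name => `url(#arrowhead-${name})`;

console.log(markerEnd('green')); // url(#arrowhead-green)
```

Keep the `<defs>` element outside whatever group gets cleared on redraw, or the arrowheads disappear after the first filter change.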

## Comment system

Click-to-comment is what sets code maps apart from other playgrounds:

1. **Click node** → Open modal with component name, file path, textarea
2. **Save comment** → Add to comments list, mark node with visual indicator (colored border)
3. **View comments** → Sidebar list with component name, comment preview, delete button
4. **Delete comment** → Remove from list, update node visual, regenerate prompt

Comments should include the component context:

```javascript
state.comments.push({
  id: Date.now(),
  target: node.id,
  targetLabel: node.label,
  targetFile: node.subtitle,
  text: userInput
});
```
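
Steps 2 through 4 can all be derived from the comments list, so the node indicator never needs separate bookkeeping. A minimal sketch, where the helper names, border colors, preview length, and sample comments are assumptions:

```javascript
// Step 2: highlight a node while at least one comment targets it (colors assumed)
function nodeBorder(comments, nodeId) {
  return comments.some(c => c.target === nodeId)
    ? { stroke: '#f59e0b', width: 2 }
    : { stroke: '#94a3b8', width: 1 };
}

// Step 3: collapse whitespace and truncate to at most `max` characters for the sidebar
function preview(text, max = 40) {
  const flat = text.replace(/\s+/g, ' ').trim();
  return flat.length <= max ? flat : flat.slice(0, max - 3) + '...';
}

// Step 4: return a new list without the deleted comment
function deleteComment(comments, id) {
  return comments.filter(c => c.id !== id);
}

// Hypothetical comments on the same node
let comments = [
  { id: 1, target: 'api-client', text: 'Add retry logic.' },
  { id: 2, target: 'api-client', text: 'Log failed requests.' },
];

comments = deleteComment(comments, 1);
console.log(nodeBorder(comments, 'api-client').width); // 2 (one comment remains)
comments = deleteComment(comments, 2);
console.log(nodeBorder(comments, 'api-client').width); // 1 (indicator cleared)
```

After each save or delete, redraw the diagram and regenerate the prompt. Write comment text into the sidebar with `textContent` rather than `innerHTML`, since it is user input.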

## Prompt output for code maps

The prompt combines system context with user comments:

```
This is the [PROJECT NAME] architecture, focusing on the [visible layers].

Feedback on specific components:

**API Client** (src/api/client.ts):
I want to add retry logic with exponential backoff here.

**Database Manager** (src/db/manager.ts):
Can we add connection pooling? Current implementation creates new connections per request.

**Auth Middleware** (src/middleware/auth.ts):
This should validate JWT tokens and extract user context.
```

Include only the comments the user added. Name the visible layers when some are hidden; drop the "focusing on" clause when the full system is shown.
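
These rules can be sketched as one function over the layer flags and the comments list. The name `buildPrompt`, the comma-separated layer wording, the project name, and leaving out the feedback heading when there are no comments are assumptions.

```javascript
// layers: { layerName: boolean }; comments: [{ targetLabel, targetFile, text }]
function buildPrompt(projectName, layers, comments) {
  const names = Object.keys(layers);
  const visible = names.filter(name => layers[name]);
  // Name layers only when some, but not all, are visible
  const partial = visible.length > 0 && visible.length < names.length;
  const focus = partial
    ? `, focusing on the ${visible.join(', ')} layer${visible.length > 1 ? 's' : ''}`
    : '';
  const parts = [`This is the ${projectName} architecture${focus}.`];

  // Assumption: skip the feedback heading when there is nothing to list
  if (comments.length > 0) {
    parts.push('Feedback on specific components:');
    for (const c of comments) {
      parts.push(`**${c.targetLabel}** (${c.targetFile}):\n${c.text}`);
    }
  }
  return parts.join('\n\n');
}

const promptText = buildPrompt(
  'Demo', // hypothetical project name
  { Client: true, Server: true, Data: false },
  [{ targetLabel: 'API Client', targetFile: 'src/api/client.ts',
     text: 'I want to add retry logic with exponential backoff here.' }]
);
console.log(promptText.split('\n')[0]);
// This is the Demo architecture, focusing on the Client, Server layers.
```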

## Pre-populating with real data

For a specific codebase, pre-populate with:

- **Nodes:** 15-25 key components with real file paths
- **Connections:** 20-40 relationships based on actual imports/calls
- **Layers:** Logical groupings (UI, API, Business Logic, Data, External)
- **Presets:** "Full System", "Frontend Only", "Backend Only", "Data Flow"

Organize nodes in horizontal bands by layer, with consistent spacing.
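
With 15-25 nodes, computing positions is less error-prone than typing them. This sketch puts each layer in its own row; the 140×45 node size and the bands starting at y = 30 and y = 130 follow the earlier examples, while the function name `layoutBands`, the horizontal gap, and the left margin are assumptions.

```javascript
// Assign x/y so each layer forms one evenly spaced horizontal band.
// Nodes whose layer is missing from layerOrder are left out of the result.
function layoutBands(nodes, layerOrder, options = {}) {
  // gapX and left are assumed defaults
  const { w = 140, h = 45, gapX = 30, left = 40, top = 30, bandHeight = 100 } = options;
  return layerOrder.flatMap((layer, row) =>
    nodes
      .filter(n => n.layer === layer)
      .map((n, col) => ({
        ...n, w, h,
        x: left + col * (w + gapX), // position within the band
        y: top + row * bandHeight,  // band position
      })));
}

// Hypothetical ids and layer assignments
const placed = layoutBands([
  { id: 'api-client', layer: 'client' },
  { id: 'app-shell', layer: 'client' },
  { id: 'auth', layer: 'server' },
], ['client', 'server']);

console.log(placed.map(n => `${n.id}@${n.x},${n.y}`).join(' '));
// api-client@40,30 app-shell@210,30 auth@40,130
```

Nodes keep their input order within a band, so listing related components next to each other reduces crossing connections.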

## Layer color palette (light theme)

| Layer | Node fill (Tailwind name) | Typical contents |
|---|---|---|
| Client/UI | #dbeafe (blue-100) | React components, hooks, pages |
| Server/API | #fef3c7 (amber-100) | Express routes, middleware, handlers |
| SDK/Core | #f3e8ff (purple-100) | Core libraries, SDK wrappers |
| Agent/Logic | #dcfce7 (green-100) | Business logic, agents, processors |
| Data | #fce7f3 (pink-100) | Database, cache, storage |
| External | #fbcfe8 (pink-200) | Third-party services, APIs |

## Example topics

- Codebase architecture explorer (modules, imports, data flow)
- Microservices map (services, queues, databases, API gateways)
- React component tree (components, hooks, context, state)
- API architecture (routes, middleware, controllers, models)
- Agent system (prompts, tools, skills, subagents)
- Data pipeline (sources, transforms, sinks, scheduling)
- Plugin/extension architecture (core, plugins, hooks, events)
