# Concept Map Template

Use this template when the playground is about learning, exploration, or mapping relationships: concept maps, knowledge gap identification, scope mapping, task decomposition with dependencies.

## Layout

```
+--------------------------------------+
|  Canvas (draggable nodes, edges)     |
|  with tooltip on hover               |
+-------------------------+------------+
|                         |            |
|  Sidebar:               | Prompt     |
|  • Knowledge levels     | output     |
|  • Connection types     |            |
|  • Node list            | [Copy]     |
|  • Actions              |            |
+-------------------------+------------+
```

Canvas-based playgrounds differ from the two-panel split layout. The interactive visual IS the control: users drag nodes and draw connections rather than adjusting sliders. The sidebar supplements the canvas with toggles and list controls.

## Control types for concept maps

| Decision | Control | Example |
|---|---|---|
| Knowledge level per node | Click-to-cycle button in sidebar list | Know → Fuzzy → Unknown |
| Connection type | Selector before drawing | calls, depends on, contains, reads from |
| Node arrangement | Drag on canvas | Spatial layout reflects mental model |
| Which nodes to include | Toggle or checkbox per node | Hide/show concepts |
| Actions | Buttons | Auto-layout (force-directed), clear edges, reset |
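
The click-to-cycle button only needs a fixed order and a wrap-around. A minimal sketch, assuming each node stores its level in a hypothetical `knowledge` field with lowercase values; `nextLevel` and `cycleKnowledge` are illustrative names.

```javascript
// Assumed encoding: lowercase strings in the order Know → Fuzzy → Unknown.
const LEVELS = ['know', 'fuzzy', 'unknown'];

// Returns the level after `level`, wrapping from the last back to the first.
function nextLevel(level) {
  return LEVELS[(LEVELS.indexOf(level) + 1) % LEVELS.length];
}

// Hypothetical click handler body: advances one node's level in place.
function cycleKnowledge(node) {
  node.knowledge = nextLevel(node.knowledge);
  return node.knowledge;
}
```

After cycling, refresh both the canvas and the prompt output, since both depend on the level.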

## Canvas rendering

Use a `<canvas>` element with manual draw calls. Key patterns:

- **Hit testing:** On mousedown/mousemove, check the mouse position against each node's bounding circle
- **Drag:** On mousedown on a node, record the offset between the cursor and the node's position, update the position on mousemove, and release on mouseup
- **Edge drawing:** Click node A, then click node B. Draw an arrow from A to B with the selected connection type
- **Tooltips:** On hover, show the node's description in a div positioned absolutely over the canvas
- **Force-directed auto-layout:** Simple spring simulation with repulsion between all node pairs and attraction along edges, iterated 100-200 times with damping
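
Hit testing, dragging, edge drawing, and hover detection all share the same mouse events, so a press on a node has to be classified as either a click or a drag. One way to sketch this, assuming hypothetical shapes `{ id, x, y, r }` for nodes and `{ from, to, type, userDrawn }` for edges; the 4px click threshold and all function names are illustrative.

```javascript
// Returns the topmost node whose circle contains (px, py), or null.
// Iterates backwards because later nodes are drawn on top.
function hitTest(nodes, px, py) {
  for (let i = nodes.length - 1; i >= 0; i--) {
    const n = nodes[i];
    if (Math.hypot(px - n.x, py - n.y) <= n.r) return n;
  }
  return null;
}

// Hypothetical state shape: { nodes, edges, edgeType }.
function createPointerController(state) {
  const CLICK_SLOP = 4;   // assumed: moving 4px or less still counts as a click
  let press = null;       // the active mousedown on a node
  let pendingFrom = null; // node A, waiting for a click on node B

  return {
    down(px, py) {
      const node = hitTest(state.nodes, px, py);
      if (!node) {
        pendingFrom = null; // pressing empty canvas cancels a half-drawn edge
        return;
      }
      press = { node, dx: px - node.x, dy: py - node.y, x0: px, y0: py, moved: false };
    },
    // Returns the hovered node (for the tooltip) when no press is active.
    move(px, py) {
      if (!press) return hitTest(state.nodes, px, py);
      if (Math.hypot(px - press.x0, py - press.y0) > CLICK_SLOP) press.moved = true;
      if (press.moved) {
        // Subtract the grab offset so the node does not jump to the cursor.
        press.node.x = px - press.dx;
        press.node.y = py - press.dy;
      }
      return null;
    },
    up() {
      if (!press) return;
      const { node, moved } = press;
      press = null;
      if (moved) return; // a drag never creates an edge
      if (!pendingFrom) {
        pendingFrom = node;
        return;
      }
      if (pendingFrom !== node) {
        state.edges.push({ from: pendingFrom.id, to: node.id, type: state.edgeType, userDrawn: true });
      }
      pendingFrom = null;
    },
  };
}
```

Feed it canvas-relative coordinates such as `e.offsetX` and `e.offsetY`, which line up with drawing coordinates only when the canvas's CSS size matches its `width` and `height` attributes.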

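The canvas keeps pixels rather than shapes, so redraw the whole scene after every state change:

```javascript
const canvas = document.querySelector('canvas');
const ctx = canvas.getContext('2d');
const W = canvas.width, H = canvas.height;

// nodes, edges, drawEdge, and drawNode are defined elsewhere in the playground
function draw() {
  ctx.clearRect(0, 0, W, H);
  edges.forEach(e => drawEdge(e));  // edges first, under nodes
  nodes.forEach(n => drawNode(n));  // nodes on top
}
```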
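
The force-directed auto-layout might look like the sketch below: inverse-square repulsion between all pairs, linear springs along edges, and damped velocities. The force laws, every constant, the clamping to the canvas, and the `{ id, x, y, r }` / `{ from, to }` shapes are assumptions to tune per map.

```javascript
// Moves nodes in place. All constants are assumed starting values.
function autoLayout(nodes, edges, W, H, iterations = 150) {
  const REPULSION = 5000; // strength of the all-pairs push
  const MIN_DIST = 10;    // caps repulsion for nearly overlapping nodes
  const SPRING = 0.02;    // stiffness of each edge
  const REST = 120;       // preferred edge length in px
  const DAMPING = 0.85;   // fraction of velocity kept per step

  const index = new Map(nodes.map((n, i) => [n.id, i]));
  const vx = new Array(nodes.length).fill(0);
  const vy = new Array(nodes.length).fill(0);

  // Applies force(d) along the line between i and j: positive pulls, negative pushes.
  const applyPair = (i, j, force) => {
    let dx = nodes[j].x - nodes[i].x;
    const dy = nodes[j].y - nodes[i].y;
    if (dx === 0 && dy === 0) dx = 1; // coincident nodes: pick a direction
    const d = Math.hypot(dx, dy);
    const f = force(d);
    vx[i] += (f * dx) / d;
    vy[i] += (f * dy) / d;
    vx[j] -= (f * dx) / d;
    vy[j] -= (f * dy) / d;
  };

  for (let step = 0; step < iterations; step++) {
    // Repulsion between all pairs.
    for (let i = 0; i < nodes.length; i++) {
      for (let j = i + 1; j < nodes.length; j++) {
        applyPair(i, j, d => -REPULSION / Math.max(d, MIN_DIST) ** 2);
      }
    }
    // Springs along edges; skip self-loops and edges whose endpoints are missing.
    for (const e of edges) {
      const i = index.get(e.from);
      const j = index.get(e.to);
      if (i === undefined || j === undefined || i === j) continue;
      applyPair(i, j, d => SPRING * (d - REST));
    }
    // Damp, move, and keep each node inside the canvas.
    nodes.forEach((n, i) => {
      vx[i] *= DAMPING;
      vy[i] *= DAMPING;
      n.x = Math.min(W - n.r, Math.max(n.r, n.x + vx[i]));
      n.y = Math.min(H - n.r, Math.max(n.r, n.y + vy[i]));
    });
  }
}
```

Call it from the Auto-layout button, then call `draw()`. The all-pairs loop is quadratic in node count, which stays cheap at 15-20 nodes.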

## Prompt output for concept maps

The prompt should be a targeted learning request shaped by the user's knowledge markings:

> "I'm learning [CODEBASE/DOMAIN]. I already understand: [know nodes]. I'm fuzzy on: [fuzzy nodes]. I have no idea about: [unknown nodes]. Here are the relationships I want to understand: [edge list in natural language]. Please explain the fuzzy and unknown concepts, focusing on these relationships. Build on what I already know. Use concrete code references."

Only include edges the user drew. In the explanation request, mention only the concepts they marked as fuzzy or unknown.
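
A possible way to fill in that prompt, assuming nodes carry hypothetical `label` and `knowledge` fields and edges carry a hypothetical `userDrawn` flag that separates them from pre-drawn ones. Dropping sentences whose list is empty is also an assumption, made so the prompt reads naturally.

```javascript
// Hypothetical shapes: node = { id, label, knowledge }, edge = { from, to, type, userDrawn }.
function buildPrompt(domain, nodes, edges) {
  const labels = new Map(nodes.map(n => [n.id, n.label]));
  const namesAt = level =>
    nodes.filter(n => n.knowledge === level).map(n => n.label).join(', ');

  // Keep only user-drawn edges and phrase each as "A <type> B".
  const relations = edges
    .filter(e => e.userDrawn && labels.has(e.from) && labels.has(e.to))
    .map(e => `${labels.get(e.from)} ${e.type} ${labels.get(e.to)}`)
    .join('; ');

  const sections = [
    ['I already understand', namesAt('know')],
    ["I'm fuzzy on", namesAt('fuzzy')],
    ['I have no idea about', namesAt('unknown')],
    ['Here are the relationships I want to understand', relations],
  ];

  return [
    `I'm learning ${domain}.`,
    // Assumption: omit a sentence entirely when its list is empty.
    ...sections.filter(([, items]) => items).map(([lead, items]) => `${lead}: ${items}.`),
    relations
      ? 'Please explain the fuzzy and unknown concepts, focusing on these relationships.'
      : 'Please explain the fuzzy and unknown concepts.',
    'Build on what I already know. Use concrete code references.',
  ].join(' ');
}
```

Passing only the visible nodes keeps hidden concepts, and any edges touching them, out of the prompt.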

## Pre-populating with real data

For codebases or domains, pre-populate with:
- **Nodes:** 15-20 key concepts with real file paths and short descriptions
- **Edges:** 20-30 pre-drawn relationships based on actual architecture
- **Knowledge:** Default all to "Fuzzy" so the user adjusts from there
- **Presets:** "Zoom out" (hide internal nodes, show only top-level), "Focus on [layer]" (highlight nodes in one area)
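
A small sketch of seed data and the two presets. The concepts, file paths, and layers are placeholders to replace with real ones, and the `topLevel`, `layer`, `hidden`, `highlighted`, and `userDrawn` fields are hypothetical.

```javascript
// Placeholder concepts and paths; a real map would list 15-20 from the codebase.
const seedNodes = [
  { id: 'app', label: 'App', file: 'src/app.js', description: 'Entry point', layer: 'ui', topLevel: true },
  { id: 'store', label: 'Store', file: 'src/store.js', description: 'Shared state', layer: 'data', topLevel: true },
  { id: 'cache', label: 'Cache', file: 'src/cache.js', description: 'Cached reads', layer: 'data', topLevel: false },
].map(n => ({ ...n, knowledge: 'fuzzy', hidden: false, highlighted: false })); // default all to Fuzzy

// Pre-drawn edges are flagged so they can be told apart from user-drawn ones.
const seedEdges = [
  { from: 'app', to: 'store', type: 'reads from', userDrawn: false },
  { from: 'store', to: 'cache', type: 'depends on', userDrawn: false },
];

// "Zoom out": hide internal nodes and clear any highlight.
const zoomOut = nodes =>
  nodes.map(n => ({ ...n, hidden: !n.topLevel, highlighted: false }));

// "Focus on [layer]": show everything and highlight one layer.
const focusOn = (nodes, layer) =>
  nodes.map(n => ({ ...n, hidden: false, highlighted: n.layer === layer }));

// An edge is drawn only when both endpoints are visible.
function visibleEdges(nodes, edges) {
  const shown = new Set(nodes.filter(n => !n.hidden).map(n => n.id));
  return edges.filter(e => shown.has(e.from) && shown.has(e.to));
}
```

Both presets change only visibility and highlighting, so the user's knowledge markings survive switching between them.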

## Example topics

- Codebase architecture map (modules, data flow, state management)
- Framework learning (how React hooks connect, Next.js data fetching layers)
- System design (services, databases, queues, caches and how they relate)
- Task decomposition (goals → sub-tasks with dependency arrows, knowledge tags)
- API surface map (endpoints grouped by resource, shared middleware, auth layers)
