# Data Explorer Template

Use this template when the playground is about data queries, APIs, pipelines, or structured configuration: SQL builders, API designers, regex builders, pipeline visuals, cron schedules.

## Layout

```
+-------------------+----------------------+
|                   |                      |
|  Controls         |  Formatted output    |
|  grouped by:      |  (syntax-highlighted |
|  • Source/tables  |   code, or a         |
|  • Columns/fields |   visual diagram)    |
|  • Filters        |                      |
|  • Grouping       |                      |
|  • Ordering       |                      |
|  • Limits         |                      |
|                   +----------------------+
|                   |  Prompt output       |
|                   |  [ Copy Prompt ]     |
+-------------------+----------------------+
```

## Control types by decision

| Decision | Control | Example |
|---|---|---|
| Select from available items | Clickable cards/chips | table names, columns, HTTP methods |
| Add filter/condition rows | Add button → row of dropdowns + input | WHERE column op value |
| Join type or aggregation | Dropdown per row | INNER/LEFT/RIGHT, COUNT/SUM/AVG |
| Limit/offset | Slider | result count 1–500 |
| Ordering | Dropdown + ASC/DESC toggle | order by column |
| On/off features | Toggle | show descriptions, include header |
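
One way to wire these controls together is to have each one write into a single state object and rebuild the query from it on every change. A minimal sketch for a SQL builder, where the state shape, the column names, and the helpers `literal` and `buildSql` are hypothetical:

```javascript
// Assumed state shape: one field per control group (all names are illustrative)
const state = {
  table: 'orders',                                        // card/chip
  columns: ['orders.user_id', 'COUNT(*)'],                // cards/chips
  joins: [{ type: 'INNER', table: 'users', on: 'orders.user_id = users.user_id' }],
  filters: [{ column: 'total', op: '>', value: 50 }],     // filter rows
  groupBy: ['orders.user_id'],
  orderBy: { column: 'COUNT(*)', dir: 'DESC' },           // dropdown + toggle
  limit: 10,                                              // slider
};

// Hypothetical helper: numbers stay bare, strings are quoted with ' doubled
function literal(value) {
  return typeof value === 'number'
    ? String(value)
    : `'${String(value).replace(/'/g, "''")}'`;
}

// Hypothetical helper: emit only the clauses the user has configured
function buildSql(s) {
  const lines = [
    `SELECT ${s.columns.length ? s.columns.join(', ') : '*'}`,
    `FROM ${s.table}`,
  ];
  for (const j of s.joins) lines.push(`${j.type} JOIN ${j.table} ON ${j.on}`);
  if (s.filters.length) {
    const conditions = s.filters.map((f) => `${f.column} ${f.op} ${literal(f.value)}`);
    lines.push(`WHERE ${conditions.join(' AND ')}`);
  }
  if (s.groupBy.length) lines.push(`GROUP BY ${s.groupBy.join(', ')}`);
  if (s.orderBy) lines.push(`ORDER BY ${s.orderBy.column} ${s.orderBy.dir}`);
  if (s.limit) lines.push(`LIMIT ${s.limit}`);
  return lines.join('\n');
}

console.log(buildSql(state));
```

The string is meant for display in the preview. A query that actually runs against a database should use bound parameters instead.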

## Preview rendering

Render syntax-highlighted output by wrapping each token in a `<span>` with a color class (`kw` for keywords, `tbl` for table names, `str` for string literals):

```javascript
function renderPreview() {
  const el = document.getElementById('preview');
  // Color-code by token type
  el.innerHTML = sql
    .replace(/\b(SELECT|FROM|WHERE|JOIN|ON|GROUP BY|ORDER BY|LIMIT)\b/g, '<span class="kw">$1</span>')
    .replace(/\b(users|orders|products)\b/g, '<span class="tbl">$1</span>')
    .replace(/'[^']*'/g, '<span class="str">$&</span>');
}
```

For pipeline-style playgrounds, render a horizontal or vertical flow diagram using positioned divs with arrow connectors.
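
A minimal sketch of such a diagram, using absolutely positioned divs and text arrows as connectors. The pixel sizes, the `flow`/`node`/`arrow` class names, and the helpers `escapeHtml` and `renderFlow` are assumptions:

```javascript
// Assumed dimensions in pixels
const NODE = { w: 120, h: 40, gap: 40 };

// Hypothetical helper: keep stage labels from being parsed as HTML
function escapeHtml(text) {
  return text.replace(/&/g, '&amp;').replace(/</g, '&lt;').replace(/>/g, '&gt;');
}

// Hypothetical helper: returns the diagram as an HTML string
function renderFlow(stages, direction = 'horizontal') {
  const horizontal = direction === 'horizontal';
  const size = horizontal ? NODE.w : NODE.h; // node extent along the flow axis
  const step = size + NODE.gap;

  // Inline style for an element placed `offset` px along the flow axis
  const place = (offset, w, h) =>
    `position:absolute;left:${horizontal ? offset : 0}px;` +
    `top:${horizontal ? 0 : offset}px;width:${w}px;height:${h}px`;

  const parts = [];
  stages.forEach((label, i) => {
    parts.push(`<div class="node" style="${place(i * step, NODE.w, NODE.h)}">${escapeHtml(label)}</div>`);
    if (i < stages.length - 1) {
      // The arrow fills the gap between this node and the next
      const [w, h] = horizontal ? [NODE.gap, NODE.h] : [NODE.w, NODE.gap];
      parts.push(`<div class="arrow" style="${place(i * step + size, w, h)}">${horizontal ? '→' : '↓'}</div>`);
    }
  });

  // Absolutely positioned children take no space, so size the container explicitly
  const length = Math.max(0, stages.length * step - NODE.gap);
  const [width, height] = horizontal ? [length, NODE.h] : [NODE.w, length];
  return `<div class="flow" style="position:relative;width:${width}px;height:${height}px">${parts.join('')}</div>`;
}

console.log(renderFlow(['source', 'filter', 'map', 'aggregate', 'output']));
```

Assign the returned string to the preview element's `innerHTML`, and style `.node` and `.arrow` in CSS.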

## Prompt output for data

Frame the prompt as a specification of what to build, not as the raw query itself:

> "Write a SQL query that joins orders to users on user_id, filters for orders after 2024-01-01 with total > $50, groups by user, and returns the top 10 users by order count."

Include the schema context (table names, column types) so the prompt is self-contained.
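
A sketch of a prompt builder that turns the user's selections into prose and appends the schema. The `spec` and `schema` shapes, the column types, and the `buildPrompt` helper are hypothetical:

```javascript
// Assumed schema: table name -> { column: type }
const schema = {
  users: { user_id: 'INTEGER', name: 'TEXT' },
  orders: { user_id: 'INTEGER', total: 'DECIMAL', created_at: 'DATE' },
};

// Assumed shape for the user's selections, phrased in plain language
const spec = {
  table: 'orders',
  join: { table: 'users', key: 'user_id' },
  filters: ['orders after 2024-01-01', 'total > $50'],
  groupBy: 'user',
  top: { count: 10, items: 'users', by: 'order count' },
};

// Hypothetical helper: one clause per configured option, then the schema
function buildPrompt(s, tables) {
  const clauses = [
    s.join ? `joins ${s.table} to ${s.join.table} on ${s.join.key}` : `selects from ${s.table}`,
  ];
  if (s.filters.length) clauses.push(`filters for ${s.filters.join(' and ')}`);
  if (s.groupBy) clauses.push(`groups by ${s.groupBy}`);
  if (s.top) clauses.push(`returns the top ${s.top.count} ${s.top.items} by ${s.top.by}`);

  // Joins clauses as "a, b, and c"
  const sentence = new Intl.ListFormat('en', { type: 'conjunction' }).format(clauses);

  const schemaLines = Object.entries(tables).map(([name, columns]) => {
    const cols = Object.entries(columns).map(([col, type]) => `${col} ${type}`);
    return `- ${name}(${cols.join(', ')})`;
  });

  return `Write a SQL query that ${sentence}.\n\nSchema:\n${schemaLines.join('\n')}`;
}

console.log(buildPrompt(spec, schema));
```

Options the user left unset produce no clause, which keeps the copied prompt short.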

## Example topics

- SQL query builder (tables, joins, filters, group by, order by, limit)
- API endpoint designer (routes, methods, request/response field builder)
- Data transformation pipeline (source → filter → map → aggregate → output)
- Regex builder (sample strings, match groups, live highlight)
- Cron schedule builder (visual timeline, interval, day toggles)
- GraphQL query builder (type selection, field picker, nested resolvers)
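
For the regex builder, the live highlight needs each match's position and capture groups, and it has to tolerate half-typed patterns. A minimal sketch, where `findMatches` and its return shape are hypothetical:

```javascript
// Hypothetical helper: collect matches for highlighting, or report a syntax error
function findMatches(pattern, sample) {
  let re;
  try {
    re = new RegExp(pattern, 'g'); // matchAll requires the g flag
  } catch (err) {
    // Incomplete patterns are expected while the user is typing
    return { error: err.message, matches: [] };
  }
  const matches = [...sample.matchAll(re)].map((m) => ({
    text: m[0],         // full match
    index: m.index,     // start offset, used to place the highlight
    groups: m.slice(1), // numbered capture groups
  }));
  return { error: null, matches };
}

console.log(findMatches('(\\d{4})-(\\d{2})', 'from 2024-01 to 2024-06'));
```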
