# Design Playground Template

Use this template when the playground is about visual design decisions: components, layouts, spacing, color, typography, animation, responsive behavior.

## Layout

```
+-------------------+----------------------+
|                   |                      |
|  Controls         |  Live component/     |
|  grouped by:      |  layout preview      |
|  • Spacing        |  (renders in a       |
|  • Color          |   mock page or       |
|  • Typography     |   isolated card)     |
|  • Shadow/Border  |                      |
|  • Interaction    |                      |
|                   +----------------------+
|                   |  Prompt output       |
|                   |  [ Copy Prompt ]     |
+-------------------+----------------------+
```

## Control types by decision

| Decision | Control | Example |
|---|---|---|
| Sizes, spacing, radius | Slider | border-radius 0–24px |
| On/off features | Toggle | show border, hover effect |
| Choosing from a set | Dropdown | font-family, easing curve |
| Colors | Hue + saturation + lightness sliders | shadow color, accent |
| Layout structure | Clickable cards | sidebar-left / top-nav / no-nav |
| Responsive behavior | Viewport-width slider | watch grid reflow at breakpoints |
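
One way to wire up the slider, toggle, dropdown, and color rows is to describe each control as data and bind it to a shared `state` object. This is a minimal sketch: the control keys, defaults, dropdown options, and the helpers `readValue`, `bindControl`, and `accentColor` are hypothetical. Only the 0–24px radius range comes from the table.

```javascript
// Hypothetical control definitions; keys, defaults, and options are assumptions.
const controls = [
  { key: 'radius', type: 'slider', min: 0, max: 24, value: 12 },
  { key: 'showBorder', type: 'toggle', value: true },
  { key: 'easing', type: 'dropdown', options: ['ease', 'ease-out', 'linear'], value: 'ease-out' },
  { key: 'accentH', type: 'slider', min: 0, max: 360, value: 220 },
  { key: 'accentS', type: 'slider', min: 0, max: 100, value: 80 },
  { key: 'accentL', type: 'slider', min: 0, max: 100, value: 55 },
];

// Seed the state object from each control's default value.
const state = Object.fromEntries(controls.map((c) => [c.key, c.value]));

// Hypothetical helper: convert a form element's raw value to the type state expects.
function readValue(control, input) {
  if (control.type === 'toggle') return input.checked;
  if (control.type === 'slider') return Number(input.value); // range inputs report strings
  return input.value;
}

// Hypothetical helper: update state on every input event, then call onChange.
function bindControl(control, input, onChange) {
  input.addEventListener('input', () => {
    state[control.key] = readValue(control, input);
    onChange();
  });
}

// Hypothetical helper: combine the three color sliders into one CSS color.
function accentColor() {
  return `hsl(${state.accentH}, ${state.accentS}%, ${state.accentL}%)`;
}
```

For the viewport-width slider, note that narrowing a preview element does not trigger `@media` width queries, which respond to the viewport. Rendering the preview in an iframe or using `@container` queries makes the breakpoints follow the slider.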

## Preview rendering

Apply state values directly to a preview element's inline styles:

```javascript
function renderPreview() {
  const el = document.getElementById('preview');
  el.style.borderRadius = state.radius + 'px';
  el.style.padding = state.padding + 'px';
  el.style.boxShadow = state.shadow
    ? `0 ${state.shadowY}px ${state.shadowBlur}px rgba(0,0,0,${state.shadowOpacity})`
    : 'none';
}
```

If the design has to work on both light and dark backgrounds, include a context toggle that switches the preview between them.
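
A context toggle can be as small as the sketch below. It assumes the preview sits inside a wrapper element (called `stage` here); that name, the color values, and the helpers `applyContext` and `toggleContext` are hypothetical.

```javascript
// Hypothetical background/text pairs; swap in the project's real surface colors.
const CONTEXTS = {
  light: { background: '#ffffff', color: '#1a1a1a' },
  dark: { background: '#121212', color: '#f0f0f0' },
};

const state = { context: 'light' };

// Hypothetical helper: style the wrapper (stage), not the component being tuned.
function applyContext(stage) {
  Object.assign(stage.style, CONTEXTS[state.context]);
}

// Hypothetical helper: flip between light and dark, then restyle the wrapper.
function toggleContext(stage) {
  state.context = state.context === 'light' ? 'dark' : 'light';
  applyContext(stage);
}
```

Styling the wrapper leaves the component's own inline styles untouched, so the toggle shows how the same values hold up in each context. A low-opacity black shadow, for example, is much harder to see on a dark background.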

## Prompt output for design

Frame the prompt as a direction to a developer, not as a spec sheet:

> "Update the card to feel soft and elevated: 12px border-radius, 24px horizontal padding, a medium box-shadow (0 4px 12px rgba(0,0,0,0.1)). On hover, lift it with translateY(-1px) and deepen the shadow slightly."

Match the user's stack: suggest Tailwind classes if they work in Tailwind, and CSS properties if they write raw CSS.
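
A prompt in this style can be generated from state by stating the intended feel first and the concrete values second. The sketch below is one possible approach: `buildPrompt`, its `format` argument, the adjectives, and the 8px threshold for "soft" are hypothetical. The Tailwind branch assumes a version with arbitrary-value classes (v3 or later), where underscores stand in for spaces.

```javascript
// Hypothetical helper: format is assumed to be 'css' or 'tailwind'.
function buildPrompt(state, format) {
  const tailwind = format === 'tailwind';
  const shadow = `0 ${state.shadowY}px ${state.shadowBlur}px rgba(0,0,0,${state.shadowOpacity})`;

  // Lead with intent; the 8px cutoff between "soft" and "crisp" is an assumption.
  const corners = state.radius >= 8 ? 'soft' : 'crisp';
  const depth = state.shadow ? 'elevated' : 'flat';

  // Follow with concrete values in the user's vocabulary.
  const parts = tailwind
    ? [`rounded-[${state.radius}px]`, `px-[${state.padding}px]`]
    : [`${state.radius}px border-radius`, `${state.padding}px horizontal padding`];

  if (state.shadow) {
    // Tailwind arbitrary values use underscores in place of spaces.
    parts.push(tailwind ? `shadow-[${shadow.replace(/ /g, '_')}]` : `a box-shadow of ${shadow}`);
  }

  return `Update the card to feel ${corners} and ${depth}: ${parts.join(', ')}.`;
}

// Values taken from the example prompt.
const card = { radius: 12, padding: 24, shadow: true, shadowY: 4, shadowBlur: 12, shadowOpacity: 0.1 };
console.log(buildPrompt(card, 'tailwind'));
// Update the card to feel soft and elevated: rounded-[12px], px-[24px], shadow-[0_4px_12px_rgba(0,0,0,0.1)].
```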

## Example topics

- Button style explorer (radius, padding, weight, hover/active states)
- Card component (shadow depth, radius, content layout, image)
- Layout builder (sidebar width, content max-width, header height, grid)
- Typography scale (base size, ratio, line heights for h1, body, and caption)
- Color palette generator (primary hue, with derived secondary/accent/surface colors)
- Dashboard density (airy → compact slider that scales everything proportionally)
- Modal/dialog (width, overlay opacity, entry animation, corner radius)
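
The typography scale and dashboard density topics both derive many values from one or two sliders. A minimal sketch, assuming a modular scale (`size = base * ratio ** step`) for font sizes and a linear multiplier for density; the step assignments, the 1.25 to 0.75 range, the token names, and both function names are hypothetical.

```javascript
// Hypothetical step assignments relative to body text (step 0).
const STEPS = { caption: -1, body: 0, h3: 1, h2: 2, h1: 3 };

// Modular scale: each step multiplies the base size by the ratio; round to 2 decimals.
function typeScale(base, ratio) {
  return Object.fromEntries(
    Object.entries(STEPS).map(([name, step]) => [
      name,
      Math.round(base * ratio ** step * 100) / 100,
    ])
  );
}

// density runs from 0 (airy) to 1 (compact); the 1.25 to 0.75 range is an assumption.
function scaleTokens(tokens, density) {
  const factor = 1.25 - 0.5 * density;
  return Object.fromEntries(
    Object.entries(tokens).map(([name, px]) => [name, Math.round(px * factor)])
  );
}

console.log(typeScale(16, 1.25));
// { caption: 12.8, body: 16, h3: 20, h2: 25, h1: 31.25 }
console.log(scaleTokens({ padding: 24, gap: 16, rowHeight: 40 }, 1));
// { padding: 18, gap: 12, rowHeight: 30 }
```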
