# Diff Review Template

Use this template when the playground is about reviewing code diffs: git commits, pull requests, or other code changes that need interactive line-by-line comments as feedback.

## Layout

```
+-------------------+----------------------------------+
|                   |                                  |
|  Commit Header:   |  Diff Content                    |
|  • Hash           |  (files with hunks)              |
|  • Message        |  with line numbers               |
|  • Author/Date    |  and +/- indicators              |
|                   |                                  |
+-------------------+----------------------------------+
|  Prompt Output Panel (fixed bottom-right)            |
|  [ Copy All ]                                        |
|  Shows all comments formatted for prompt             |
+------------------------------------------------------+
```

Diff review playgrounds display git diffs with syntax highlighting. Users click lines to add comments, which become part of the generated prompt for code review feedback.

## Control types for diff review

| Feature | Control | Behavior |
|---|---|---|
| Line commenting | Click any diff line | Opens textarea below the line |
| Comment indicator | Badge on commented lines | Shows which lines have feedback |
| Save/Cancel | Buttons in comment box | Persist or discard comment |
| Copy prompt | Button in prompt panel | Copies all comments to clipboard |
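
One way to wire these controls is a single delegated click listener on a container, so the wiring survives when the diff is re-rendered inside it. This is a minimal sketch: `resolveAction`, `wireControls`, and the `data-action` / `data-for-line` attributes are hypothetical names, and it assumes each comment box is a sibling of its `.diff-line` rather than a child.

```javascript
// Hypothetical helper: map a click target to the control it belongs to.
function resolveAction(target) {
  // Assumed markup: <button data-action="save" data-for-line="0-1-5">
  const button = target.closest('[data-action]');
  if (button) {
    return {
      action: button.dataset.action,
      lineId: button.dataset.forLine ?? null,
      element: button,
    };
  }

  // Otherwise, a click anywhere on a diff line selects that line.
  const line = target.closest('.diff-line');
  if (line) {
    return { action: 'select', lineId: line.dataset.lineId, element: line };
  }

  return null; // e.g. a click inside the textarea
}

// Hypothetical helper: one listener dispatches to the matching handler.
function wireControls(container, handlers) {
  container.addEventListener('click', (event) => {
    const resolved = resolveAction(event.target);
    if (resolved && handlers[resolved.action]) {
      handlers[resolved.action](resolved.lineId, resolved.element);
    }
  });
}
```

Usage might look like `wireControls(document.body, { select: selectLine, save: saveComment })`.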

## Diff rendering

Parse the raw diff into a structured array of files, hunks, and lines for rendering:

```javascript
const diffData = [
  {
    file: "path/to/file.py",
    hunks: [
      {
        header: "@@ -41,13 +41,13 @@ function context",
        lines: [
          { type: "context", oldNum: 41, newNum: 41, content: "unchanged line" },
          { type: "deletion", oldNum: 42, newNum: null, content: "removed line" },
          { type: "addition", oldNum: null, newNum: 42, content: "added line" },
        ]
      }
    ]
  }
];
```
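
Rendering and commenting both need a stable ID and a single display line number per row. A minimal sketch that builds its own IDs as `fileIndex-hunkIndex-lineIndex` and reports deleted lines by their old line number; `flattenDiff` is a hypothetical helper.

```javascript
// Hypothetical helper: walk files -> hunks -> lines and emit one record per row.
function flattenDiff(diffData) {
  return diffData.flatMap((fileDiff, fileIdx) =>
    fileDiff.hunks.flatMap((hunk, hunkIdx) =>
      hunk.lines.map((line, lineIdx) => ({
        // This helper builds the ID from the file, hunk, and line indices.
        lineId: `${fileIdx}-${hunkIdx}-${lineIdx}`,
        file: fileDiff.file,
        // Deletions have no new line number, so fall back to the old one.
        lineNum: line.newNum ?? line.oldNum,
        type: line.type,
        content: line.content,
      }))
    )
  );
}
```

Index-based IDs stay the same across re-renders as long as `diffData` does not change, whereas line numbers alone can collide (a deletion and an addition may both be line 42).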

## Line type styling

| Type | Background | Text Color | Prefix |
|---|---|---|---|
| `context` | transparent | default | ` ` (space) |
| `addition` | green tint (#dafbe1 light / rgba(46,160,67,0.15) dark) | green (#1a7f37 light / #7ee787 dark) | `+` |
| `deletion` | red tint (#ffebe9 light / rgba(248,81,73,0.15) dark) | red (#cf222e light / #f85149 dark) | `-` |
| `hunk-header` | blue tint (#ddf4ff light) | blue (#0969da light) | `@@` |
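
The table can be applied with a small lookup that turns each row into a CSS class, two gutter cells, and prefixed text. This is a sketch; `lineCells` and `hunkHeaderCells` are hypothetical helpers, and it assumes the colors live in CSS rules keyed on the type class.

```javascript
// Prefix per line type, taken from the table.
const PREFIX = { context: ' ', addition: '+', deletion: '-' };

// Hypothetical helper: the cells for one commentable diff line.
function lineCells(line) {
  return {
    className: `diff-line ${line.type}`,
    // Leave a gutter blank when the line does not exist on that side.
    oldNum: line.oldNum === null ? '' : String(line.oldNum),
    newNum: line.newNum === null ? '' : String(line.newNum),
    text: PREFIX[line.type] + line.content,
  };
}

// Hypothetical helper: the header text already starts with "@@", so no prefix is added.
function hunkHeaderCells(hunk) {
  return { className: 'hunk-header', oldNum: '', newNum: '', text: hunk.header };
}
```

Leaving `diff-line` off the header row keeps it out of selectors for commentable lines, and `white-space: pre` on the text cell preserves the context prefix and indentation.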

## Comment system

Each diff line gets a unique `lineId`, which keys its saved comment and forms the element IDs of its comment box and textarea:

```javascript
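const comments = {}; // { lineId: commentText }

// Highlight the clicked line and open its comment box (only one is open at a time)
function selectLine(lineId, lineEl) {
  // Deselect the previous line and close its comment box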
  document.querySelectorAll('.diff-line.selected').forEach(el =>
    el.classList.remove('selected'));
  document.querySelectorAll('.comment-box.active').forEach(el =>
    el.classList.remove('active'));

  // Select new
  lineEl.classList.add('selected');
  document.getElementById(`comment-box-${lineId}`).classList.add('active');
}

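// Store the comment; saving an empty textarea deletes it.
// Assumes the playground defines renderDiff() to redraw the diff from diffData.
function saveComment(lineId) {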
  const textarea = document.getElementById(`textarea-${lineId}`);
  const comment = textarea.value.trim();

  if (comment) {
    comments[lineId] = comment;
  } else {
    delete comments[lineId];
  }

  renderDiff(); // Re-render to show comment indicator
  updatePromptOutput();
}
```
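
The Cancel button needs the opposite of `saveComment`: discard the draft without touching the saved comment. A minimal sketch using the same element IDs; `cancelComment` is a hypothetical name, and the `doc` parameter is only there to make it easy to test.

```javascript
// Hypothetical helper: discard unsaved edits and close the comment box.
function cancelComment(lineId, comments, doc = document) {
  // Restore the last saved text, or clear the box if nothing was saved.
  doc.getElementById(`textarea-${lineId}`).value = comments[lineId] ?? '';

  // Undo the classes that selectLine added.
  doc.getElementById(`comment-box-${lineId}`).classList.remove('active');
  doc.querySelector(`[data-line-id="${lineId}"]`).classList.remove('selected');
}
```

Resetting the textarea means that reopening the line shows the saved comment rather than an abandoned draft.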

## Prompt output format

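Build the prompt text from the saved comments, with one entry (file, line number, code, comment) per commented line. The `prompt-content` element ID is an assumption; use the ID of your prompt panel:

```javascript
// Assumed ID: point this at the prompt panel's output element
const promptContent = document.getElementById('prompt-content');

function updatePromptOutput() {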
  const commentKeys = Object.keys(comments);

  if (commentKeys.length === 0) {
    promptContent.innerHTML = '<span class="no-comments">Click on any line to add a comment...</span>';
    return;
  }

  let output = 'Code Review Comments:\n\n';

  commentKeys.forEach(lineId => {
    const lineEl = document.querySelector(`[data-line-id="${lineId}"]`);
    const file = lineEl.dataset.file;
    const lineNum = lineEl.dataset.lineNum;
    const content = lineEl.dataset.content;

    output += `📍 ${file}:${lineNum}\n`;
    output += `   Code: ${content.trim()}\n`;
    output += `   Comment: ${comments[lineId]}\n\n`;
  });

  promptContent.textContent = output;
}
```
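
`Object.keys` returns keys like `0-1-5` in insertion order, so entries appear in the order they were written rather than the order of the diff. If diff order reads better, a numeric comparator is one option. This sketch assumes IDs are hyphen-separated indices with the same number of parts; `compareLineIds` is a hypothetical helper.

```javascript
// Hypothetical helper: order IDs like "0-1-5" part by part, numerically.
function compareLineIds(a, b) {
  const left = a.split('-').map(Number);
  const right = b.split('-').map(Number);
  for (let i = 0; i < left.length; i++) {
    if (left[i] !== right[i]) return left[i] - right[i];
  }
  return 0;
}

// The default string sort would place "0-1-10" before "0-1-5".
const orderedIds = ['1-0-2', '0-1-10', '0-1-5'].sort(compareLineIds);
// ['0-1-5', '0-1-10', '1-0-2']
```

In `updatePromptOutput`, this would be `Object.keys(comments).sort(compareLineIds)`.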

## Data attributes for line elements

Store metadata on each line element for prompt generation:

```html
<div class="diff-line addition"
     data-line-id="0-1-5"
     data-file="src/utils/handler.py"
     data-line-num="45"
     data-content="subagent_id = tracker.register()">
  <!-- line numbers, +/- prefix, and code go here -->
</div>
```
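
Source code often contains `"`, `<`, and `&`, which break the markup (or inject HTML) when interpolated into an attribute unescaped. A minimal sketch for building this element as a string; `escapeHtml` and `renderLineHtml` are hypothetical helpers, and using the old line number for deletions is an assumption.

```javascript
// Hypothetical helper: escape characters that are special in HTML text and attributes.
function escapeHtml(text) {
  const entities = { '&': '&amp;', '<': '&lt;', '>': '&gt;', '"': '&quot;', "'": '&#39;' };
  return String(text).replace(/[&<>"']/g, (ch) => entities[ch]);
}

// Hypothetical helper: one diff line with the data attributes the prompt reads back.
function renderLineHtml(lineId, file, line) {
  const lineNum = line.newNum ?? line.oldNum; // assumption: old number for deletions
  const content = escapeHtml(line.content);
  return (
    `<div class="diff-line ${escapeHtml(line.type)}"` +
    ` data-line-id="${escapeHtml(lineId)}"` +
    ` data-file="${escapeHtml(file)}"` +
    ` data-line-num="${lineNum}"` +
    ` data-content="${content}">${content}</div>`
  );
}
```

The browser decodes the entities when parsing, so `lineEl.dataset.content` yields the original code. Building elements with `createElement`, `dataset`, and `textContent` avoids manual escaping altogether.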

## Pre-populating with real data

To create a diff viewer for a specific commit:

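1. Run `git show <commit> --format="%H%n%s%n%an%n%ad" -p`, which prints the hash, subject, author name, and author date on the first four lines, followed by the patch
2. Parse the patch into the `diffData` structure
3. Show the hash, message, author, and date in the commit header section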
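
Steps 2 and 3 can be sketched as one pass over the command's output. `parseGitShow` is a hypothetical helper; it assumes a non-merge commit, git's default `a/` and `b/` path prefixes, and unquoted file names.

```javascript
// Hypothetical helper: parse `git show` output into commit metadata and diffData.
function parseGitShow(text) {
  const rows = text.split('\n');
  const [hash, message, author, date] = rows; // order set by the --format string
  const diffData = [];
  let file = null;
  let hunk = null;
  let oldNum = 0, newNum = 0;   // next line number on each side
  let oldLeft = 0, newLeft = 0; // lines still expected in the current hunk

  for (const row of rows.slice(4)) {
    // Inside a hunk: classify the row by its first character.
    if (oldLeft > 0 || newLeft > 0) {
      const content = row.slice(1);
      if (row.startsWith('+')) {
        hunk.lines.push({ type: 'addition', oldNum: null, newNum: newNum++, content });
        newLeft--;
      } else if (row.startsWith('-')) {
        hunk.lines.push({ type: 'deletion', oldNum: oldNum++, newNum: null, content });
        oldLeft--;
      } else if (!row.startsWith('\\')) { // skip "\ No newline at end of file"
        hunk.lines.push({ type: 'context', oldNum: oldNum++, newNum: newNum++, content });
        oldLeft--;
        newLeft--;
      }
      continue;
    }

    // Assumption: default a/ and b/ prefixes; keep the new path.
    const fileMatch = row.match(/^diff --git a\/.+ b\/(.+)$/);
    if (fileMatch) {
      file = { file: fileMatch[1], hunks: [] };
      diffData.push(file);
      continue;
    }

    // A count omitted from the hunk header means 1.
    const hunkMatch = row.match(/^@@ -(\d+)(?:,(\d+))? \+(\d+)(?:,(\d+))? @@/);
    if (hunkMatch && file) {
      hunk = { header: row, lines: [] };
      file.hunks.push(hunk);
      oldNum = Number(hunkMatch[1]);
      oldLeft = Number(hunkMatch[2] ?? 1);
      newNum = Number(hunkMatch[3]);
      newLeft = Number(hunkMatch[4] ?? 1);
    }
  }

  return { commit: { hash, message, author, date }, diffData };
}
```

Counting down the hunk sizes matters because a deleted line whose text starts with `-- ` appears as `--- ...` in the patch and would otherwise look like a file header.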

## Theme support

Support both light and dark modes:

```css
/* Light mode */
body { background: #f6f8fa; color: #1f2328; }
.file-card { background: #ffffff; border: 1px solid #d0d7de; }
.diff-line.addition { background: #dafbe1; }
.diff-line.deletion { background: #ffebe9; }

/* Dark mode: scoped so it does not always override the light rules above */
@media (prefers-color-scheme: dark) {
  body { background: #0d1117; color: #c9d1d9; }
  .file-card { background: #161b22; border: 1px solid #30363d; }
  .diff-line.addition { background: rgba(46, 160, 67, 0.15); }
  .diff-line.deletion { background: rgba(248, 81, 73, 0.15); }
}
```

## Interactive features

- **Hover hint:** Show "Click to comment" tooltip on line hover
- **Comment indicator:** Badge (💬) on lines with saved comments
- **Toast notification:** "Copied to clipboard!" feedback on copy
- **Edit existing:** Allow editing previously saved comments
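
The copy button and toast can be sketched with the Clipboard API. `copyPrompt`, `showToast`, the `visible` class, the failure message, and the 2-second duration are assumptions for illustration.

```javascript
let toastTimer = null;

// Hypothetical helper: show a message, then hide it after `ms` (assumed 2000).
function showToast(toastEl, message, ms = 2000) {
  toastEl.textContent = message;
  toastEl.classList.add('visible'); // assumed CSS class that reveals the toast
  clearTimeout(toastTimer); // restart the timer on repeated clicks
  toastTimer = setTimeout(() => toastEl.classList.remove('visible'), ms);
}

// Hypothetical helper: copy the prompt text and report whether it worked.
async function copyPrompt(text, toastEl, clipboard = navigator.clipboard) {
  try {
    await clipboard.writeText(text);
    showToast(toastEl, 'Copied to clipboard!');
    return true;
  } catch {
    // The API is missing outside secure contexts, and the write can be denied.
    showToast(toastEl, 'Copy failed. Select the text and copy it manually.');
    return false;
  }
}
```

Call it from the Copy All click handler with the prompt panel's `textContent`, since browsers may require a user gesture for clipboard writes.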

## Example topics

- Git commit review (single commit diff with line comments)
- Pull request review (multiple commits, file-level and line-level comments)
- Code diff comparison (before/after refactoring)
- Merge conflict resolution (showing both versions with annotations)
- Code audit (security review with findings per line)
