# Document Critique Template

Use this template when the playground helps review and critique documents: SKILL.md files, READMEs, specs, proposals, or any text that needs structured feedback through an approve/reject/comment workflow.

## Layout

```
+---------------------------+--------------------+
|                           |                    |
|  Document content         |  Suggestions panel |
|  with line numbers        |  (filterable list) |
|  and suggestion           |  • Approve         |
|  highlighting             |  • Reject          |
|                           |  • Comment         |
|                           |                    |
+---------------------------+--------------------+
|  Prompt output (approved + commented items)    |
|  [ Copy Prompt ]                               |
+------------------------------------------------+
```

## Key components

### Document panel (left)
- Display full document with line numbers
- Highlight lines with suggestions using a colored left border
- Color-code by status: pending (amber), approved (green), rejected (red, reduced opacity)
- Click a suggestion card to scroll to the relevant line
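
The click-to-scroll behavior can be sketched as follows, assuming each rendered line carries a `data-line` attribute with its 1-based number. The attribute and the `scrollToSuggestion` name are hypothetical.

```javascript
// Hypothetical helper; assumes each line element has a data-line="N" attribute.
function scrollToSuggestion(suggestion, root = document) {
  // Use the first number in "Line 3" or "Lines 17-24" as the scroll target
  const match = suggestion.lineRef.match(/\d+/);
  if (!match) return false;

  const lineEl = root.querySelector(`[data-line="${match[0]}"]`);
  if (!lineEl) return false; // the referenced line was not rendered

  lineEl.scrollIntoView({ behavior: 'smooth', block: 'center' });
  return true;
}
```

A card would then call it from its click handler, e.g. `card.addEventListener('click', () => scrollToSuggestion(s))`.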

### Suggestions panel (right)
- Filter tabs: All / Pending / Approved / Rejected
- Header stats showing the count for each status
- Each suggestion card shows:
  - Line reference (e.g., "Line 3" or "Lines 17-24")
  - The suggestion text
  - Action buttons: Approve / Reject / Comment (or Reset if already decided)
  - Optional textarea for user comments
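
A minimal sketch of the logic behind the tabs, stats, and buttons, assuming filter values are the lowercase tab names. The helper names are hypothetical.

```javascript
// Hypothetical helpers; assumes activeFilter is "all" or a status value.
function visibleSuggestions({ suggestions, activeFilter }) {
  if (activeFilter === 'all') return suggestions;
  return suggestions.filter(s => s.status === activeFilter);
}

// Counts for the header stats; starts at zero so empty statuses still display
function countByStatus(suggestions) {
  const counts = { pending: 0, approved: 0, rejected: 0 };
  for (const s of suggestions) counts[s.status] += 1;
  return counts;
}

// Decided cards show Reset instead of Approve / Reject / Comment
function cardActions(suggestion) {
  return suggestion.status === 'pending'
    ? ['Approve', 'Reject', 'Comment']
    : ['Reset'];
}
```

Computing the counts from the full list rather than the filtered one keeps the header stats stable when the user switches tabs.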

### Prompt output (bottom)
- Builds the requested changes only from approved suggestions and user comments; shows a placeholder when there are neither
- Groups items under Approved Improvements, Additional Feedback, and Rejected (listed for context only)
- Copy button with "Copied!" feedback
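
One way to wire up the copy feedback, using the browser's `navigator.clipboard.writeText`. The `copyPrompt` name, the "Copy failed" label, and the 1500 ms delay are assumptions.

```javascript
// Hypothetical helper; the failure label and 1500 ms delay are assumptions.
async function copyPrompt(button, text, clipboard = navigator.clipboard) {
  try {
    await clipboard.writeText(text);
    button.textContent = 'Copied!';
  } catch {
    // Clipboard API unavailable or permission denied
    button.textContent = 'Copy failed';
  }
  // Restore the fixed label so repeated clicks cannot leave "Copied!" stuck
  setTimeout(() => { button.textContent = 'Copy Prompt'; }, 1500);
}
```

`navigator.clipboard` is only exposed in secure contexts, so the failure branch gives the user a cue to select and copy the text manually.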

## State structure

```javascript
const suggestions = [
  {
    id: 1,
    lineRef: "Line 3",
    targetText: "description: Creates interactive...",
    suggestion: "The description is too long. Consider shortening.",
    category: "clarity",  // clarity, completeness, performance, accessibility, ux
    status: "pending",    // pending, approved, rejected
    userComment: ""
  },
  // ... more suggestions
];

let state = {
  suggestions: [...],
  activeFilter: "all",
  activeSuggestionId: null
};
```
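
The card buttons map to small transitions on this state. A sketch with hypothetical helper names, assuming Reset returns a suggestion to pending without discarding the user's comment:

```javascript
// Hypothetical helper: returns a new state with one suggestion changed.
function updateSuggestion(state, id, changes) {
  return {
    ...state,
    suggestions: state.suggestions.map(s => (s.id === id ? { ...s, ...changes } : s))
  };
}

const approve = (state, id) => updateSuggestion(state, id, { status: 'approved' });
const reject = (state, id) => updateSuggestion(state, id, { status: 'rejected' });
const comment = (state, id, text) => updateSuggestion(state, id, { userComment: text });

// Assumption: Reset clears the decision but keeps userComment
const reset = (state, id) => updateSuggestion(state, id, { status: 'pending' });
```

A click handler would run something like `state = approve(state, 1)` and then re-render both panels and the prompt output. Returning new objects leaves the embedded `suggestions` array untouched.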

## Suggestion matching to lines

Match suggestions to document lines by parsing the lineRef:

```javascript
const suggestion = state.suggestions.find(s => {
  const match = s.lineRef.match(/Line[s]?\s*(\d+)/);
  if (match) {
    const targetLine = parseInt(match[1]);
    return Math.abs(targetLine - lineNum) <= 2; // fuzzy match nearby lines
  }
  return false;
});
```
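
Because `find` returns the first suggestion within tolerance, a nearby suggestion can shadow an exact one: with "Line 3" listed before "Line 5", line 5 matches "Line 3". One possible alternative picks the closest match instead; the helper names and the `tolerance` parameter are hypothetical.

```javascript
// Hypothetical helper: "Lines 17-24" -> { start: 17, end: 24 }
function parseLineRef(lineRef) {
  const match = lineRef.match(/Lines?\s*(\d+)(?:\s*-\s*(\d+))?/);
  if (!match) return null;
  const start = Number(match[1]);
  return { start, end: match[2] ? Number(match[2]) : start };
}

// Hypothetical helper: nearest suggestion within tolerance, or null
function findClosestSuggestion(suggestions, lineNum, tolerance = 2) {
  let best = null;
  let bestDistance = Infinity;
  for (const s of suggestions) {
    const range = parseLineRef(s.lineRef);
    if (!range) continue;
    // 0 inside the range, otherwise the gap to the nearer edge
    const distance = Math.max(range.start - lineNum, lineNum - range.end, 0);
    // Strict < means the earlier suggestion wins ties
    if (distance <= tolerance && distance < bestDistance) {
      best = s;
      bestDistance = distance;
    }
  }
  return best;
}
```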

## Document rendering

Handle markdown-style formatting inline:

```javascript
// Skip ``` lines, wrap content in code-block-wrapper
if (line.startsWith('```')) {
  inCodeBlock = !inCodeBlock;
  // Open or close wrapper div
}

// Headers
if (line.startsWith('# ')) renderedLine = `<h1>...</h1>`;
if (line.startsWith('## ')) renderedLine = `<h2>...</h2>`;

// Inline formatting (outside code blocks)
renderedLine = renderedLine.replace(/`([^`]+)`/g, '<code>$1</code>');
renderedLine = renderedLine.replace(/\*\*([^*]+)\*\*/g, '<strong>$1</strong>');
```

## Prompt output generation

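Request changes only for actionable items, and list rejected suggestions as context. The `prompt-output` element id and the placeholder text are illustrative:

```javascript
function updatePrompt() {
  // Assumption: the prompt panel is an element with id "prompt-output"
  const output = document.getElementById('prompt-output');
  const approved = state.suggestions.filter(s => s.status === 'approved');
  const rejected = state.suggestions.filter(s => s.status === 'rejected');
  const withComments = state.suggestions.filter(s => s.userComment?.trim());

  if (approved.length === 0 && withComments.length === 0) {
    // Nothing actionable yet: show a placeholder (illustrative wording)
    output.textContent = 'Approve or comment on a suggestion to build a prompt.';
    return;
  }

  let prompt = 'Please update [DOCUMENT] with the following changes:\n\n';

  if (approved.length > 0) {
    prompt += '## Approved Improvements\n\n';
    for (const s of approved) {
      prompt += `**${s.lineRef}:** ${s.suggestion}`;
      if (s.userComment?.trim()) {
        prompt += `\n  → User note: ${s.userComment.trim()}`;
      }
      prompt += '\n\n';
    }
  }

  // Additional feedback from non-approved items with comments
  const feedback = withComments.filter(s => s.status !== 'approved');
  if (feedback.length > 0) {
    prompt += '## Additional Feedback\n\n';
    for (const s of feedback) {
      prompt += `**${s.lineRef}:** ${s.userComment.trim()}\n\n`;
    }
  }

  // Rejected items listed for context only
  if (rejected.length > 0) {
    prompt += '## Rejected (for context)\n\n';
    for (const s of rejected) {
      prompt += `- ${s.lineRef}: ${s.suggestion}\n`;
    }
  }

  output.textContent = prompt.trimEnd();
}
```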

## Styling highlights

```css
.doc-line.has-suggestion {
  border-left: 3px solid #bf8700;  /* amber for pending */
  background: rgba(191, 135, 0, 0.08);
}

.doc-line.approved {
  border-left-color: #1a7f37;  /* green */
  background: rgba(26, 127, 55, 0.08);
}

.doc-line.rejected {
  border-left-color: #cf222e;  /* red */
  background: rgba(207, 34, 46, 0.08);
  opacity: 0.6;
}
```
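
The `approved` and `rejected` rules override the border color and background but set no border width or style, so a line still needs `has-suggestion` for the border's width and style. A small sketch of building the class list (the `docLineClass` name is hypothetical):

```javascript
// Hypothetical helper: class string for a line, given its matched suggestion (if any).
function docLineClass(suggestion) {
  const classes = ['doc-line'];
  if (suggestion) {
    classes.push('has-suggestion'); // supplies the border and the amber pending style
    if (suggestion.status !== 'pending') classes.push(suggestion.status);
  }
  return classes.join(' ');
}

console.log(docLineClass({ status: 'approved' })); // doc-line has-suggestion approved
```

All three selectors have equal specificity, so the status rules must stay after `.has-suggestion` in the stylesheet to take effect.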

## Pre-populating suggestions

When building a critique playground for a specific document:

1. Read the document content
2. Analyze it and generate suggestions, each with:
   - Specific line references
   - Clear, actionable suggestion text
   - Category tags (clarity, completeness, performance, accessibility, ux)
3. Embed both the document content and the suggestions array in the HTML
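
The embedding step needs care because documents often contain backticks, `${...}`, or a literal `</script>` that would break a hand-written template literal. A minimal sketch using JSON serialization; the helper names and the `documentLines` variable are hypothetical.

```javascript
// Hypothetical helper: JSON that is safe to place inside a <script> element.
// Escaping "<" stops a closing script tag in the data from ending the element early.
function toScriptLiteral(value) {
  return JSON.stringify(value).replace(/</g, '\\u003c');
}

// Hypothetical helper; documentLines is an assumed variable name
function buildDataScript(documentText, suggestions) {
  return [
    '<script>',
    `const documentLines = ${toScriptLiteral(documentText.split(/\r?\n/))};`,
    `const suggestions = ${toScriptLiteral(suggestions)};`,
    '<\/script>'
  ].join('\n');
}
```

The browser decodes `\u003c` back to `<` when it parses the string literals, so the embedded text matches the original document.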

## Example use cases

- SKILL.md review (skill definition quality, completeness, clarity)
- README critique (documentation quality, missing sections, unclear explanations)
- Spec review (requirements clarity, missing edge cases, ambiguity)
- Proposal feedback (structure, argumentation, missing context)
- Code comment review (docstring quality, inline comment usefulness)
